# Claude Code setups

How people on the team actually configure Claude Code. Each subdirectory holds one kind of setup:

- [`hooks/`](hooks/): hook examples
- [`claude-md/`](claude-md/): real `CLAUDE.md` files with commentary
- [`settings/`](settings/): `settings.json` examples
- [`workflows/`](workflows/): end-to-end personal setups that combine the above
- [`mods/`](mods/): plugins that change what Claude Code does or draw their own UI

Every entry follows [`_template/README.md`](../_template/README.md) and the [pre-flight checklist](../_template/PREFLIGHT.md). These are personal setups shared as-is, not recommendations.
